---
name: eli5
description: Explain a topic like I'm a 5-year-old. Use when the user types /eli5 <topic> or asks for a dead-simple picture explainer of how something works.
---

# eli5

Explain this topic like I know nothing about it, using an HTML artifact with big pictures and few words.

Topic: $ARGUMENTS
